# Deal Desk — a Claude Managed Agents workshop

Workshop sample code. Not maintained and not accepting contributions.

A chat-first UI over a multi-agent M&A research team, built on the Claude
Managed Agents API. A coordinator agent delegates to four research sub-agents
in parallel, reads prior-deal lessons from a memory store, can reach Linear
via MCP + Vault, and emits a graded investment thesis. The UI streams every
event and lets you confirm gated tool calls, define outcomes inline, and tab
into each sub-agent's thread.

All companies and financials are fictitious.

## Repo layout

```
starter/      The app you build during the workshop. The UI, event reducer,
              and provisioning are done — the API route handlers are stubbed
              with TODOs. Start here.
solution/     The finished reference. Diff against starter/ when stuck.
seed/         Shared workshop assets: agent configs, sandbox env, memory
              entries, fictional target CSVs, the outcome rubric.
bin/          Idempotent provisioning scripts that call the Managed Agents API
              and write IDs into the root .env, which is copied into both apps.
```

`starter/` and `solution/` are the same Next.js app, except that the route
handlers in `app/api/` are filled in only in `solution/`. Diff them any time:

```bash
diff -ru starter/app/api solution/app/api
```

## Prerequisites

- An Anthropic API key with the Managed Agents beta enabled
- The `ant` CLI: `brew install anthropics/tap/ant` on macOS, or see the
  [quickstart](https://platform.claude.com/docs/en/managed-agents/quickstart)
  for Linux and other platforms
- [bun](https://bun.sh) and `jq`

## Setup

Provision once from the repo root; both apps share the resources:

```bash
cp .env.example .env
# Fill in ANTHROPIC_API_KEY.

./bin/setup.sh               # provisions environment, sub-agents, coordinator
                             # (v1, no roster), memory store, files; writes
                             # the IDs back into .env and copies it into each app
./bin/enable-multiagent.sh   # adds the sub-agent roster to the coordinator → v2
                             # (you'll run this mid-workshop, but it's safe now)

(cd starter && bun install)  # subshell, so you stay at the repo root
```

`setup.sh` is idempotent: re-running it reuses existing IDs instead of creating
duplicates. The coordinator is the exception. It is recreated at v1 each time,
because `agents.update` cannot remove an existing `multiagent` block. Sessions
always use the latest agent version, so once `enable-multiagent.sh` has run,
new sessions get the sub-agent roster. Because re-running `setup.sh` resets the
coordinator to v1, run `enable-multiagent.sh` again afterwards to restore it.
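
The real script is shell, but the reuse-or-create rule is easy to see in a
small TypeScript sketch. `ensureId`, `provision`, and `fakeCreate` are the
sketch's own helpers; `fakeCreate` stands in for an API call.

```typescript
// Sketch only: helper names and map keys are the sketch's own, not the repo's.
type EnvMap = Record<string, string>;

// Return the saved ID if there is one, otherwise create and record a new one.
function ensureId(
  env: EnvMap,
  key: string,
  create: () => string,
  alwaysRecreate = false,
): string {
  const existing = env[key];
  if (existing && !alwaysRecreate) return existing;
  const id = create();
  env[key] = id;
  return id;
}

// Stand-in for a provisioning call: hands out id_1, id_2, ...
let createdCount = 0;
const fakeCreate = (): string => `id_${++createdCount}`;

function provision(env: EnvMap): void {
  ensureId(env, "memoryStore", fakeCreate); // reused across runs
  ensureId(env, "coordinator", fakeCreate, true); // fresh on every run
}

const savedEnv: EnvMap = {};
provision(savedEnv);
provision(savedEnv);
// The memory store keeps id_1; the coordinator moves from id_2 to id_3.
console.log(savedEnv);
```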

## Run

```bash
cd starter && bun dev
# open http://localhost:3000
```

Each app reads its own `.env`, which `setup.sh` syncs from the repo-root `.env`.
`lib/anthropic.ts` reads that file directly, so an `ANTHROPIC_API_KEY` exported
in your shell won't shadow it.
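
A minimal sketch of that precedence, not the contents of `lib/anthropic.ts`.
`parseEnv` and `readSetting` are the sketch's own helpers, and the parser
handles plain unquoted `KEY=value` lines.

```typescript
// Sketch only: handles unquoted KEY=value lines and whole-line # comments.
function parseEnv(text: string): Record<string, string> {
  const vars: Record<string, string> = {};
  for (const raw of text.split(/\r?\n/)) {
    const line = raw.trim();
    if (line === "" || line.startsWith("#")) continue;
    const eq = line.indexOf("=");
    if (eq <= 0) continue; // skip lines with no key
    vars[line.slice(0, eq).trim()] = line.slice(eq + 1).trim();
  }
  return vars;
}

// The value comes straight from the file, so a shell export can't shadow it.
function readSetting(key: string, fileText: string): string | undefined {
  return parseEnv(fileText)[key];
}

const apiKey = readSetting(
  "ANTHROPIC_API_KEY",
  "# local settings\nANTHROPIC_API_KEY=from-file\n",
);
console.log(apiKey); // prints "from-file"
```

In an app you would pass `readFileSync(".env", "utf8")` as
the last argument. Next.js does the opposite by default: a variable
already set in `process.env` takes priority over the `.env` file.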

## What you'll build

`starter/README.md` walks through the seven exercises. In short:

| TODO | File | API surface |
| --- | --- | --- |
| 1. List sessions | `app/api/sessions/route.ts` | `sessions.list` |
| 2. Create a session | `app/api/sessions/route.ts` | `sessions.create` — agent, environment, resource mounts, vault |
| 3. Send messages and outcomes | `app/api/steer/[id]/route.ts` | `sessions.events.send` — `user.message`, `user.define_outcome` |
| 4. Retrieve a session | `app/api/session/[id]/route.ts` | `sessions.retrieve` |
| 5. Bridge the event stream | `app/api/stream/[id]/route.ts` | `sessions.events.list` + `sessions.events.stream` → SSE |
| 6. Confirm gated tool calls | `app/api/confirm/[id]/route.ts` | `sessions.events.send` — `user.tool_confirmation` |
| 7. Delete a session | `app/api/session/[id]/route.ts` | `sessions.delete` |
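
TODO 5 combines two sources, past events and live events, which may overlap.
One possible shape is sketched here, assuming each event has a unique `id`.
`SessionEvent`, `makeEncoder`, and `bridge` are hypothetical names, and the two
async iterables stand in for the results of `sessions.events.list` and
`sessions.events.stream`.

```typescript
// Sketch only: the event shape is an assumption, not the API's schema.
type SessionEvent = { id: string; type: string };

// Encode events as SSE frames, returning null for IDs already sent.
function makeEncoder(): (e: SessionEvent) => string | null {
  const seen = new Set<string>();
  return (e) => {
    if (seen.has(e.id)) return null;
    seen.add(e.id);
    // JSON.stringify escapes newlines, so the payload fits one data: line.
    return `id: ${e.id}\ndata: ${JSON.stringify(e)}\n\n`;
  };
}

// Replay past events first, then follow the live stream without repeats.
async function* bridge(
  past: AsyncIterable<SessionEvent>,
  live: AsyncIterable<SessionEvent>,
): AsyncGenerator<string> {
  const encode = makeEncoder();
  for (const source of [past, live]) {
    for await (const e of source) {
      const frame = encode(e);
      if (frame !== null) yield frame;
    }
  }
}
```

A route handler would write these frames to a response served as
`text/event-stream`. Opening the live stream before listing past events is one
way to avoid missing events between the two calls; the dedup set absorbs the
overlap.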

Already done for you and worth reading:

| Feature | Where |
| --- | --- |
| Per-thread event streams | `app/api/stream/[id]/thread/[threadId]/route.ts` |
| List sub-agent threads (`threads.list`) | `app/api/session/[id]/threads/route.ts` |
| SSE encoder / dedup / error bridge | `lib/sse.ts` |
| Event → chat message reducer | `lib/chat.ts` |
| Agent + sub-agent definitions | `seed/agents/*.yaml` |
| Sandbox config | `seed/environments/research.yaml` |
| UI | `components/ChatPanel.tsx`, `SessionRail.tsx`, `ai/*` |
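
To orient yourself before reading `lib/chat.ts`, here is a rough sketch of an
event-to-message reducer. It handles four event types and lists only the
fields it reads.

```typescript
// Sketch only: event types are trimmed to the fields used below.
type TextBlock = { type: "text"; text: string };

type ChatEvent =
  | { type: "user.message"; id: string; content: TextBlock[] }
  | { type: "agent.message"; id: string; content: TextBlock[] }
  | { type: "agent.tool_use"; id: string; name: string; evaluated_permission?: string }
  | { type: "user.tool_confirmation"; tool_use_id: string; result: "allow" | "deny" };

type ChatMessage = {
  id: string;
  role: "user" | "agent" | "tool";
  text: string;
  state?: "pending" | "approved" | "denied";
};

const textOf = (content: TextBlock[]) => content.map((b) => b.text).join("");

// Pure function: returns a new message list and never mutates the old one.
function reduceChat(messages: ChatMessage[], e: ChatEvent): ChatMessage[] {
  switch (e.type) {
    case "user.message":
      return [...messages, { id: e.id, role: "user", text: textOf(e.content) }];
    case "agent.message":
      return [...messages, { id: e.id, role: "agent", text: textOf(e.content) }];
    case "agent.tool_use":
      // Show the call as waiting for confirmation only when it evaluated to "ask".
      return [
        ...messages,
        {
          id: e.id,
          role: "tool",
          text: e.name,
          state: e.evaluated_permission === "ask" ? "pending" : undefined,
        },
      ];
    case "user.tool_confirmation": {
      // Update the matching tool message instead of appending a new one.
      const state = e.result === "allow" ? "approved" : "denied";
      return messages.map(
        (m): ChatMessage => (m.id === e.tool_use_id ? { ...m, state } : m),
      );
    }
  }
}

const sampleEvents: ChatEvent[] = [
  {
    type: "user.message",
    id: "sevt_m1",
    content: [{ type: "text", text: "Review the target" }],
  },
  { type: "agent.tool_use", id: "sevt_t1", name: "bash", evaluated_permission: "ask" },
  { type: "user.tool_confirmation", tool_use_id: "sevt_t1", result: "allow" },
];
const chat = sampleEvents.reduce(reduceChat, [] as ChatMessage[]);
console.log(chat);
```

Keeping the reducer pure means the same function can rebuild a chat from
replayed events and extend it from live ones.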

## Optional: MCP + Vault via Linear

The coordinator can read open diligence issues from Linear over MCP, with the
end user's Linear token held in a Vault. To try it, fill in `LINEAR_API_KEY`
and `LINEAR_TEAM_ID` in `.env`, run `./bin/seed-linear.sh` to create some
fictional diligence issues, and create a Vault holding the same token. Then set
`VAULT_ID` to that Vault's ID and toggle "MCP" on in the New Session modal.
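
One way the toggle might feed into session creation is sketched here.
`vaultIdsFor` is hypothetical, and both returning a list of IDs and failing
early on a missing `VAULT_ID` are assumptions rather than the app's behavior.

```typescript
// Sketch only: hypothetical helper, not part of the repo.
function vaultIdsFor(
  mcpEnabled: boolean,
  env: Record<string, string | undefined>,
): string[] {
  // With the toggle off, attach no Vault at all.
  if (!mcpEnabled) return [];
  const vaultId = env["VAULT_ID"];
  // Fail before creating a session that could not authenticate to Linear.
  if (!vaultId) throw new Error("MCP is on but VAULT_ID is not set in .env");
  return [vaultId];
}

console.log(vaultIdsFor(true, { VAULT_ID: "example-vault-id" }));
```

Only the Vault's ID passes through this function; the Linear token itself
stays in the Vault.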
